# Individual Contributor License Agreement ("Agreement") v2.2

Thank you for your interest in the Claude for Financial Advisors project (the "Project"), owned and managed by Anthropic, PBC (the "Company"). To clarify the intellectual property license granted with Contributions from any person or entity, the Company must have on file a signed Contributor License Agreement ("CLA") from each Contributor, indicating agreement with the license terms below. This Agreement is for Your protection as a Contributor as well as the protection of the Company and its users. It does not change Your rights to use Your own Contributions for any other purpose.

You accept and agree to the following terms and conditions for Your Contributions (present and future) that You submit to the Company. In return, the Company shall not use Your Contributions in a way that is contrary to the public benefit or inconsistent with its bylaws in effect at the time of the Contribution. Except for the license granted herein to the Company and recipients of software distributed by the Company, You reserve all right, title, and interest in and to Your Contributions.

## 1. Definitions

"You" (or "Your") shall mean the copyright owner or legal entity authorized by the copyright owner that is making this Agreement with the Company. For legal entities, the entity making a Contribution and all other entities that control, are controlled by, or are under common control with that entity are considered to be a single Contributor. For the purposes of this definition, "control" means (i) the power, direct or indirect, to cause the direction or management of such entity, whether by contract or otherwise, or (ii) ownership of fifty percent (50%) or more of the outstanding shares, or (iii) beneficial ownership of such entity.

"Contribution" shall mean any original work of authorship, including any modifications or additions to an existing work, that is intentionally submitted by You to the Company for inclusion in, or documentation of, any of the products owned or managed by the Company (the "Work"). For the purposes of this definition, "submitted" means any form of electronic, verbal, or written communication sent to the Company or its representatives, including but not limited to communication on electronic mailing lists, source code control systems, and issue tracking systems that are managed by, or on behalf of, the Company for the purpose of discussing and improving the Work, but excluding communication that is conspicuously marked or otherwise designated in writing by You as "Not a Contribution."

## 2. Grant of Copyright License

Subject to the terms and conditions of this Agreement, You hereby grant to the Company and to recipients of software distributed by the Company a perpetual, worldwide, non-exclusive, no-charge, royalty-free, irrevocable copyright license to reproduce, prepare derivative works of, publicly display, publicly perform, sublicense, and distribute Your Contributions and such derivative works.

## 3. Grant of Patent License

Subject to the terms and conditions of this Agreement, You hereby grant to the Company and to recipients of software distributed by the Company a perpetual, worldwide, non-exclusive, no-charge, royalty-free, irrevocable (except as stated in this section) patent license to make, have made, use, offer to sell, sell, import, and otherwise transfer the Work, where such license applies only to those patent claims licensable by You that are necessarily infringed by Your Contribution(s) alone or by combination of Your Contribution(s) with the Work to which such Contribution(s) was submitted. If any entity institutes patent litigation against You or any other entity (including a cross-claim or counterclaim in a lawsuit) alleging that your Contribution, or the Work to which you have contributed, constitutes direct or contributory patent infringement, then any patent licenses granted to that entity under this Agreement for that Contribution or Work shall terminate as of the date such litigation is filed.

## 4. Legal Entitlement

You represent that You are legally entitled to grant the above license. If Your employer(s) has rights to intellectual property that You create that includes Your Contributions, You represent that You have received permission to make Contributions on behalf of that employer, that Your employer has waived such rights for Your Contributions to the Company, or that Your employer has executed a separate Corporate CLA with the Company.

## 5. Original Creation

You represent that each of Your Contributions is Your original creation (see section 7 for submissions on behalf of others). You represent that Your Contribution submissions include complete details of any third-party license or other restriction (including, but not limited to, related patents and trademarks) of which you are personally aware and which are associated with any part of Your Contributions.

## 6. Support and Warranties

You are not expected to provide support for Your Contributions, except to the extent You desire to provide support. You may provide support for free, for a fee, or not at all. Unless required by applicable law or agreed to in writing, You provide Your Contributions on an "AS IS" BASIS, WITHOUT WARRANTIES OR CONDITIONS OF ANY KIND, either express or implied, including, without limitation, any warranties or conditions of TITLE, NON-INFRINGEMENT, MERCHANTABILITY, or FITNESS FOR A PARTICULAR PURPOSE.

## 7. Third-Party Work

Should You wish to submit work that is not Your original creation, You may submit it to the Company separately from any Contribution, identifying the complete details of its source and of any license or other restriction (including, but not limited to, related patents, trademarks, and license agreements) of which You are personally aware, and conspicuously marking the work as "Submitted on behalf of a third-party: [named here]".

## 8. Notification

You agree to notify the Company of any facts or circumstances of which You become aware that would make these representations inaccurate in any respect.
