# Code of Conduct

## Our commitment

We are committed to providing a welcoming and respectful environment for everyone who participates in this project, regardless of age, body size, disability, ethnicity, gender identity and expression, level of experience, nationality, personal appearance, race, religion, or sexual identity and orientation.

## Expected behavior

* Use welcoming and inclusive language.
* Respect differing viewpoints and experiences.
* Accept constructive criticism gracefully.
* Focus on what is best for the community and the project.
* Show empathy toward other community members.

## Unacceptable behavior

* Harassment, intimidation, or discrimination in any form, whether public or private.
* Trolling, insulting or derogatory comments, and personal or political attacks.
* Publishing others' private information without their explicit permission.
* Other conduct that could reasonably be considered inappropriate in a professional setting.

## Scope

This Code of Conduct applies in all project spaces, including issues, pull requests, discussions, and any other communication channel associated with this project. It also applies when an individual represents the project in public spaces.

## Reporting

If you experience or witness unacceptable behavior, contact a project maintainer directly through GitHub. If the report does not need to be private, you may open an issue instead. Reports will be reviewed and kept as confidential as the reporting channel allows.

## Enforcement

Participants who violate this Code of Conduct may be warned, temporarily banned, or permanently removed from the project, as determined by the project maintainers. Maintainers who do not follow or enforce this Code of Conduct may face the same consequences.

## Attribution

This Code of Conduct is adapted from the Contributor Covenant, version 2.1.
