# Contributing to Claude for Financial Advisors

**This repository is not actively maintained or monitored.** It is published as a reference implementation. Pull requests and issues may not receive a response. The guidance below is for anyone forking or adapting the plugin, and applies to any pull request that does get reviewed.

Everything in this repo is Markdown and JSON.

## Before your first PR

Sign the Contributor License Agreement (CLA). The first time you open a pull request, the CLA Assistant bot will comment with a link to the [CLA](CLA.md) and ask you to confirm. Reply with `I have read the CLA Document and I hereby sign the CLA` and the check will pass. You only need to do this once.

## What goes where

- **Skills** live in `skills/<skill-name>/SKILL.md`, with the same frontmatter the existing skills use (`name`, `description`). Keep the description short; it is the signal that triggers the skill. Supporting material goes in `skills/<skill-name>/templates/` or `skills/<skill-name>/references/`.
- **Agents** live in `agents/<name>.md`. Each one has a single, narrow job and states which connectors it reads from.
- **Connectors** are declared once in `.mcp.json` and described in [README.md](README.md). Add a connector only when a skill actually reads from it.
- **Provider files** hold what is particular to querying one provider's system, the details that change when that system does: how to word a question to it, which conversation a question belongs in, and what to do with an answer only it gives. They live in `providers/<provider>/<job>.md`, one folder per provider, with the folder named after its connector's key in `.mcp.json` (for example, `providers/cais/ask-caisey.md`). Skills and agents describe connector behaviour generically and never a single provider's, so provider-specific detail goes here. The files are read in these cases:
  - `source-extract`, which makes the plugin's reads of a connected system, lists `providers/` before its first call and reads the folder for the system it was sent to.
  - `research-read`, which searches a connected research platform for the topics a skill hands it, does the same for that platform.
  - Post-meeting reads a research provider's folder before its one search for the piece named in a meeting's action item.
  - A skill whose lead can finish one of those reads itself tells the lead to do the same, in the same generic wording.
  - A skill whose output carries a provider's citations tells its lead to read that provider's files when the advisor asks to see a source the provider cited.
  - Onboarding reads the folder of each system the advisor has just connected, looking for an example it can show a new advisor without any client data (`providers/cais/new-advisor-example.md`).

  In short, a provider's files are read when a skill reads that provider, shows a source it cited, or shows what it offers once connected, and at no other time. Unlike `partials/`, nothing here is attached when a skill loads.
- **Partials** in `partials/` are passages several skills share, each attached where a `SKILL.md` names it as `@${CLAUDE_PLUGIN_ROOT}/partials/<path>`.
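
Several of these conventions can be checked mechanically. The script below is a minimal sketch, not part of the repo: `check_layout` and `frontmatter_keys` are hypothetical names, and it assumes that frontmatter is a `---` delimited block at the top of `SKILL.md` and that `.mcp.json` keys its connectors under a top-level `mcpServers` object. Adjust those assumptions if your fork differs.

```python
import json
import re
from pathlib import Path

# Matches @${CLAUDE_PLUGIN_ROOT}/partials/<path>, dropping any trailing period.
PARTIAL_REF = re.compile(r"@\$\{CLAUDE_PLUGIN_ROOT\}/(partials/[\w./-]*[\w-])")


def frontmatter_keys(text: str) -> set[str]:
    """Hypothetical helper: top-level keys of a leading `---` block (assumed format)."""
    lines = text.splitlines()
    if not lines or lines[0].strip() != "---":
        return set()
    keys = set()
    for line in lines[1:]:
        if line.strip() == "---":
            return keys
        match = re.match(r"([\w-]+):", line)  # indented (nested) lines do not match
        if match:
            keys.add(match.group(1))
    return set()  # the block was never closed, so treat it as absent


def check_layout(root: Path) -> list[str]:
    """Hypothetical helper: return one message per layout problem under root."""
    problems = []
    for skill in sorted(root.glob("skills/*/SKILL.md")):
        text = skill.read_text(encoding="utf-8")
        rel = skill.relative_to(root).as_posix()
        keys = frontmatter_keys(text)
        for key in ("name", "description"):
            if key not in keys:
                problems.append(f"{rel}: frontmatter is missing {key}")
        for ref in PARTIAL_REF.findall(text):
            if not (root / ref).is_file():
                problems.append(f"{rel}: {ref} does not exist")

    # Assumption: connector keys sit under "mcpServers" in .mcp.json.
    mcp = root / ".mcp.json"
    connectors = {}
    if mcp.is_file():
        connectors = json.loads(mcp.read_text(encoding="utf-8")).get("mcpServers", {})
    for folder in sorted(root.glob("providers/*")):
        if folder.is_dir() and folder.name not in connectors:
            problems.append(f"providers/{folder.name}: no matching connector key")
    return problems


if __name__ == "__main__":
    for problem in check_layout(Path(".")):
        print(problem)
```

Run it from the repository root; no output means it found no problems. It scans for keys rather than parsing YAML so that it needs only the standard library.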

## Design rules

- **No client data in the repo.** Demo material must be clearly fictional. Never paste real statements, holdings, names, or account numbers, even redacted.
- **Every write to an external system pauses for advisor approval.** A skill may draft a CRM note, task, or client message, but it must stop and ask before anything leaves the session.
- **No trade recommendations or execution.** Skills describe options and surface data; the advisor decides.
- **Client-facing output routes through `/compliance`.** If a skill produces something a client might see, say so in the skill and point at the compliance check.
- **Degrade gracefully.** When a connector is not available, fall back to paste or upload rather than failing.
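
Skills express these rules as Markdown instructions rather than code, but the approval and fallback rules describe a control flow that is easy to sketch. The snippet below is only an illustration of that flow: every function and parameter name is hypothetical.

```python
from typing import Callable, Optional


def read_input(
    connector: Optional[Callable[[], str]],
    ask_for_paste_or_upload: Callable[[], str],
) -> str:
    """Hypothetical: read from the connector, else fall back to the advisor."""
    if connector is None:  # the connector is not available
        return ask_for_paste_or_upload()
    return connector()


def write_with_approval(
    draft: str,
    advisor_approves: Callable[[str], bool],
    send: Callable[[str], None],
) -> bool:
    """Hypothetical: send the draft only after the advisor approves it."""
    if not advisor_approves(draft):
        return False  # nothing leaves the session
    send(draft)
    return True
```

The two paths are asymmetric: a read with no available connector falls back and carries on, while a write without approval simply does not happen.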

## Checks

Before pushing, confirm `.claude-plugin/plugin.json`, `.claude-plugin/marketplace.json`, and `.mcp.json` are valid JSON and that any relative paths referenced from a `SKILL.md` exist. The `check-mcp-urls` workflow probes every connector URL on pull requests that touch `.mcp.json`.
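
One way to run the two local checks is sketched below. `pre_push_problems` is a hypothetical helper, not a script shipped with the repo, and it assumes relative paths appear as inline Markdown links resolved against the skill's own folder; paths mentioned in plain text or backticks still need a manual look. It does not probe connector URLs, which is left to the workflow.

```python
import json
import re
from pathlib import Path
from urllib.parse import urlparse

JSON_FILES = (
    ".claude-plugin/plugin.json",
    ".claude-plugin/marketplace.json",
    ".mcp.json",
)
# Assumption: paths are written as inline links, e.g. [text](templates/note.md).
LINK_TARGET = re.compile(r"\]\(([^)\s]+)\)")


def pre_push_problems(root: Path) -> list[str]:
    """Hypothetical helper: report invalid JSON and broken relative links."""
    problems = []
    for name in JSON_FILES:
        try:
            json.loads((root / name).read_text(encoding="utf-8"))
        except FileNotFoundError:
            problems.append(f"{name}: missing")
        except json.JSONDecodeError as err:
            problems.append(f"{name}: invalid JSON at line {err.lineno}")

    for skill in sorted(root.glob("skills/*/SKILL.md")):
        rel = skill.relative_to(root).as_posix()
        for target in LINK_TARGET.findall(skill.read_text(encoding="utf-8")):
            path = target.split("#", 1)[0]  # drop any #fragment
            # Skip in-page anchors, URLs, and absolute paths.
            if not path or urlparse(path).scheme or path.startswith("/"):
                continue
            if not (skill.parent / path).exists():
                problems.append(f"{rel}: {path} does not exist")
    return problems


if __name__ == "__main__":
    for problem in pre_push_problems(Path(".")):
        print(problem)
```

To check a single JSON file without a script, `python -m json.tool .mcp.json` prints the parsed file or reports the syntax error.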

## Reporting issues

You can open a GitHub issue, but this repository is not actively monitored and issues may not receive a response. For security concerns, follow [SECURITY.md](SECURITY.md) instead.
