# Claude for Financial Advisors

A plugin from Anthropic that gives financial advisors a set of ready-to-run workflows for Claude Cowork. Through third-party connectors, the workflows draw live data from the tools the advisor's firm already uses.

The plugin is a set of skills written as plain instructions (Markdown and JSON). It holds no client data: when an advisor runs a skill, Claude pulls what it needs from the connected third-party systems. The advisor must explicitly approve any action that writes back to an external system (e.g. CRM updates, client drafts). Claude gathers, organizes, summarizes, compares and presents information, while the advisor exercises judgment, makes the recommendation and gives the advice.
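
The plugin expresses this approval rule as instructions, not code, but the control flow can be sketched in a few lines. This is a minimal illustration only: `ProposedWrite`, `apply_approved`, and the `approve` and `write` callbacks are hypothetical names, not part of the plugin.

```python
from dataclasses import dataclass
from typing import Callable


@dataclass(frozen=True)
class ProposedWrite:
    """Hypothetical record of one change Claude proposes to an external system."""
    system: str
    summary: str


def apply_approved(
    proposals: list[ProposedWrite],
    approve: Callable[[ProposedWrite], bool],  # stands in for the advisor's decision
    write: Callable[[ProposedWrite], None],    # stands in for a connector's write tool
) -> list[ProposedWrite]:
    """Hypothetical helper: write only the proposals the advisor explicitly approves."""
    written = []
    for proposal in proposals:
        # Anything other than an explicit True (such as None for no answer) is a refusal.
        if approve(proposal) is True:
            write(proposal)
            written.append(proposal)
    return written


# Example: the advisor approves the CRM update and declines the client draft.
external_log: list[ProposedWrite] = []
apply_approved(
    [ProposedWrite("crm", "Add meeting note"), ProposedWrite("email", "Save client draft")],
    approve=lambda p: p.system == "crm",
    write=external_log.append,
)
print([p.summary for p in external_log])  # ['Add meeting note']
```

The design point is the default: without an explicit yes, nothing reaches the external system.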

Educational and operational support for advisors; not investment, legal, or tax advice.

**Maintenance status:** Reference implementation. Not actively maintained or monitored, and not accepting contributions. Issues and pull requests may not receive a response. This project is provided AS IS, without warranty.

## Skills

| Skill | What it does |
| :---- | :---- |
| `/onboarding` | Guided first-run setup: learns the advisor's firm, priorities, and tech stack, then connects their tools and runs a sample demo. |
| `/pre-meeting` | Builds a client review prep doc: snapshot, relationship signals, open items, portfolio review, planning topics, agenda, and talking points. |
| `/post-meeting` | Turns a meeting artifact or transcript into a CRM note plus the action items and opportunities raised, linking any research piece that is named; shows them in one batch for approval, writes what's approved, and offers to file the record. |
| `/compliance` | Pre-checks client-facing material against the SEC Marketing Rule, antifraud provisions, books-and-records requirements, and Regulation Best Interest (Reg BI); produces a findings table, suggested disclosures, and a clean redraft. When asked for a draft, writes it to the checklist's standard and reviews it the same way. |
| `/prospect-intake` | Normalizes a prospect's statements into a summary, an analyst handoff, and a what-to-expect memo. |
| `/portfolio-rebalance-review` | Reviews performance, drift vs. the investment policy statement (IPS) or model, and model mapping; drafts a tax-aware rebalance plan for the advisor to evaluate (with alternatives on request) and a memo documenting the advisor's rationale. |
| `/alts-brief` | Prepares a meeting-ready read on a household's alternative investments, sized against the liquid book. |
| `/estate-and-tax-brief` | Cross-checks the estate plan against actual account titling and beneficiaries, runs a prior-year tax look-back, and optionally creates CRM follow-up tasks. |
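
To make the drift review in `/portfolio-rebalance-review` concrete, here is a minimal sketch that takes drift as current weight minus target weight, flagged against the rebalancing band. The skill's default band is ±5% absolute, or the firm's stated band, and bands may differ by liquidity tier as the IPS specifies. Drift is computed only where both the target and the current weight are in hand; otherwise it is left pending. The function name and the portfolio figures are hypothetical.

```python
def drift_report(
    values: dict[str, float],   # market value per asset class
    targets: dict[str, float],  # target weight per asset class, as a fraction
    bands: dict[str, float],    # band per asset class, where the IPS specifies one
    default_band: float = 0.05, # the skill's default: ±5% absolute
) -> dict[str, tuple[float, bool] | None]:
    """Hypothetical helper: map each asset class to (drift, outside_band), or None when pending."""
    total = sum(values.values())
    if total <= 0:
        raise ValueError("portfolio value must be positive")
    report = {}
    # Use the union so holdings with no target, and targets with no holding, both appear.
    for asset in sorted(values.keys() | targets.keys()):
        if asset not in values or asset not in targets:
            report[asset] = None  # pending: a missing target or weight is never guessed
            continue
        drift = values[asset] / total - targets[asset]
        report[asset] = (drift, abs(drift) > bands.get(asset, default_band))
    return report


# Made-up figures, for illustration only.
report = drift_report(
    values={"equity": 670_000, "bonds": 290_000, "cash": 40_000},
    targets={"equity": 0.60, "bonds": 0.35, "cash": 0.05},
    bands={},
)
for asset, result in report.items():
    if result is None:
        print(f"{asset}: pending")
        continue
    drift, flagged = result
    print(f"{asset}: {drift:+.1%} flagged={flagged}")
# bonds: -6.0% flagged=True
# cash: -1.0% flagged=False
# equity: +7.0% flagged=True
```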

Each skill pulls from whichever connectors are live and falls back to paste/upload when a system isn't connected. Every write to a client system pauses for advisor approval.
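
The per-system fallback can be sketched as follows. This is an illustration under stated assumptions, not the plugin's implementation: `gather_inputs`, the system names, and the source labels are hypothetical.

```python
from typing import Callable


def gather_inputs(
    needed: list[str],
    live_readers: dict[str, Callable[[], str]],  # one read call per connected system
    ask_advisor: Callable[[str], str],           # stands in for a paste/upload request
) -> dict[str, tuple[str, str]]:
    """Hypothetical helper: map each needed system to (source, data)."""
    inputs = {}
    for system in needed:
        if system in live_readers:
            inputs[system] = ("connector", live_readers[system]())
        else:
            # Not connected: fall back to whatever the advisor pastes or uploads.
            inputs[system] = ("paste/upload", ask_advisor(system))
    return inputs


# Example: the CRM is connected, the custodian is not.
inputs = gather_inputs(
    needed=["crm", "custodian"],
    live_readers={"crm": lambda: "notes from CRM"},
    ask_advisor=lambda system: f"uploaded {system} statement",
)
print(inputs["custodian"])  # ('paste/upload', 'uploaded custodian statement')
```

Because the choice is made per system, one missing connector does not block the whole skill.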

## Connectors

| Connector | What it does |
| :---- | :---- |
| 55ip | J.P. Morgan Asset Management (55ip) extends tax transition technology to Claude, so advisors can evaluate the tax impact of moving a client's holdings into a new portfolio. |
| Addepar | Brings investment intelligence into Claude, giving advisors governed access to portfolio data, analytics and workflows across public and private markets. |
| BlackRock | Brings Advisor Center’s portfolio analytics, model portfolios, and investment research resources to advisors through Claude. |
| Black Diamond | Brings portfolio, performance, holdings, and rebalancing data into Claude, so advisors can review their book, spot clients out of tolerance, surface tax-loss harvesting opportunities, and, with their approval, generate client reports, tasks, and rebalance sessions. |
| CAIS | CAIS opens its alternative investment platform to advisors in Claude, so they can query fund data, review manager and fund performance, and see a client's public and private holdings together. |
| Capital Group | Brings Capital Group’s Insights, Outlooks, Chart Stories, and Practice Lab research into Claude for meeting prep and client conversations, with each piece’s author, publish date, and source link. |
| Conquest Planning | Conquest brings its Strategic Advice Manager planning engine into Claude, so advisors can create new client plans, review and apply strategies, update existing plans, and prepare for client meetings, all in one place. |
| Envestnet Tamarac | Brings portfolio and performance reporting, including reconciliation status, from Tamarac into Claude so that advisors can conduct household reviews, drift checks, and meeting prep. |
| FINNY | FINNY, the growth and prospecting platform, connects Claude to an advisor's campaign results by channel and sequence step, and lets advisors enrich prospect lists from their CRM or upload new lists directly in Claude. |
| Flourish Financial | Flourish connects Claude to financial advisors’ books of business, enabling them to work with client information, check rates, manage invitations, and prepare for client meetings, all within Claude. |
| Franklin Templeton | Franklin Templeton provides publicly approved fund and share-class information in Claude, including performance, fees, NAV, holdings, distributions, and fund documents, along with its published market and investment insights. |
| iCapital | Brings a client’s alternatives book into Claude, with holdings and performance across private funds, so advisors can see NAV against commitments, unfunded capital, recent calls, and distributions alongside the liquid portfolio. |
| Invesco | Invesco brings portfolio intelligence and practice management insights into Claude through its Invesco for Advisors connector. |
| Jump | Jump, an AI platform for financial professionals, gives Claude client context (meetings, documents, tasks) and Jump-built skills that prepare next steps for the advisor’s review. |
| MoneyGuide | Brings a household's financial plan into Claude: net worth, probability of success, and goals. |
| MSCI | MSCI brings its proprietary data and analytics into Claude, so wealth firms can assess investment options across public and private markets, monitor performance, and evaluate rebalancing opportunities. |
| Nevis | Nevis, the AI platform for wealth management, draws on client information from meetings, documents, and communications to support meeting prep and follow-up in Claude. |
| Orion Advisor Solutions | Brings portfolio and performance reporting from Orion Connect, and client records from Redtail CRM, into Claude so that advisors can conduct household reviews, drift checks, and meeting prep. |
| Schwab | Brings custodial data from Schwab into Claude: accounts, balances, positions and their lots, transactions, and alerts. |
| Vanguard | Brings information on Vanguard's model portfolios and advisor investment solutions into Claude, so advisors can draw on its trusted research, portfolio construction, and asset allocation expertise when making decisions for clients. |
| Wealthbox | Connects Claude to client records and meeting history to power onboarding, meeting prep, and follow-up. |
| Wealth.com | Gives Claude a structured view of each client’s estate plan, including trust and will summaries, and the full balance sheet, so advisors can begin document review using an organized summary of available information instead of a binder full of documents. |
| Zocks | Brings Claude the client intelligence Zocks captures from every conversation, including profiles, goals, life events, and commitments. |

These join other connectors already available in Claude, including Microsoft 365, Salesforce, Box, FactSet, S&P Global, Morningstar, and more.

The Claude for Financial Advisors plugin bundles advisor skills and connectors into a single install. It has been tested with BlackRock, Charles Schwab, Addepar, Envestnet, iCapital, Orion, Wealthbox, Wealth.com, and Zocks; advisors choose which of these to connect during guided setup. Some partners also offer their own plugins: BlackRock is launching one for Advisor Center, joining existing plugins from S&P Global and LSEG.

## Installation

```
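# Register the GitHub repository as a plugin marketplace
claude plugin marketplace add anthropics/claude-for-financial-advisors
# Install the plugin from that marketplace
claude plugin install claude-for-financial-advisors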
```

## Contributing

This repo is not actively monitored (see the maintenance status above). [CONTRIBUTING.md](CONTRIBUTING.md) describes how the plugin is put together and the design rules to keep if you fork or adapt it, plus the CLA requirement in case a pull request is ever reviewed.

## Security

To report a security vulnerability, see [SECURITY.md](SECURITY.md).

**Security considerations.** The skills and agents here are instructions, not code. Some guardrails are structural: the file-parsing subagents are allowlisted to read-only tools, and the connector-reading subagents are denied shell, file-write, and web tools. The rest depend on the model following its instructions and are not enforced by the runtime: advisor approval before any write, connector-reading subagents never calling a connector's write or send tools, and arithmetic running in a shell that never sees document text.

Subagents read content from third parties: prospect statements, client emails, CRM notes, testimonials. Treat that content as untrusted. That rule is written into each extracting agent, and also into `post-meeting` and `compliance`, whose main-conversation input can itself read like instructions. A value taken from such content is escaped when placed in a table cell and, in a spreadsheet conversion, stored as text, never as a formula.

If you adapt these agents, keep the read-only and shell rules in place, prefer connectors that expose read-only tools, and do not widen any agent's tool list without reviewing what it ingests.
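
If you add tooling around these agents, the escaping rule for untrusted values might look like the sketch below. It assumes Markdown tables and CSV output, and uses backslash escapes for table cells and the common apostrophe-prefix defense against CSV formula injection. Both function names and the character sets are assumptions, not taken from the plugin.

```python
import re

# Assumed set of leading characters that spreadsheet programs may treat as a formula.
FORMULA_PREFIXES = ("=", "+", "-", "@")


def escape_table_cell(value: str) -> str:
    """Hypothetical helper: keep an untrusted value inside one Markdown table cell."""
    flat = " ".join(value.split())  # newlines would otherwise end the row
    # Escape cell separators, link brackets, raw HTML, and code spans.
    return re.sub(r"([\\|\[\]<>`])", r"\\\1", flat)


def as_spreadsheet_text(value: str) -> str:
    """Hypothetical helper: stop a CSV field from being evaluated as a formula."""
    if value.startswith(("\t", "\r")) or value.lstrip().startswith(FORMULA_PREFIXES):
        return "'" + value
    return value


print(escape_table_cell("Note | see [link](x)\nnext"))  # Note \| see \[link\](x) next
print(as_spreadsheet_text("=SUM(A1:A9)"))  # '=SUM(A1:A9)
```

The apostrophe prefix also turns negative numbers into text, so apply it to free-text fields rather than to validated numeric ones. Escaping protects the output format only; it does not stop a model from following instructions embedded in the content.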

## Disclosure

**Important Information: For Financial Professional Use Only**

Anthropic provides this plugin as an AI-powered technology service to assist financial professionals with research, analysis, information retrieval, issue identification, and the preparation of drafts, summaries, presentations, and other work product. Anthropic is a technology provider only and is not acting as, or holding itself out as, an investment adviser, broker-dealer, bank, lender, fiduciary, insurance intermediary, payment services provider, or other regulated financial services provider.

The plugin supports professional workflows but does not provide investment advice, personalized recommendations, suitability determinations, portfolio allocations, target prices, rankings, or recommendations regarding any security, investment, financial product, transaction, counterparty, or strategy. Anthropic does not make investment decisions, act on behalf of clients or users, monitor accounts, portfolios, holdings, customers, or market activity, exercise discretion or authority over any account or transaction, facilitate or execute transactions, provide ongoing portfolio management or advisory services, or consider any person's financial circumstances, investment objectives, risk tolerance, tax status, or other personal characteristics when generating outputs.

Outputs are generated by AI in response to user prompts and may contain errors, omissions, inaccuracies, incomplete information, or outdated information. No output constitutes investment, legal, tax, accounting, regulatory, compliance, or other professional advice; a recommendation, suitability or fiduciary determination; a credit or underwriting decision; or an offer, solicitation, or recommendation to engage in any transaction or strategy. Outputs must be independently reviewed and may not be relied upon as the sole basis for any investment, trading, lending, underwriting, compliance, supervisory, or customer-related decision.

Users remain solely responsible for all investment decisions, client communications, supervisory review, recordkeeping, and compliance with applicable laws, regulations, and firm policies. Anthropic does not monitor, supervise, or assess the suitability, legality, appropriateness, or compliance of actions taken based on outputs. The plugin is intended only for appropriately licensed, registered, authorized, or approved firms and financial professionals. Content obtained from third-party providers remains subject to applicable third-party terms and restrictions. Outputs are not intended for direct distribution to clients, investors, or the public without any review and approval required by the user's firm.

## License

Licensed under the [Apache License, Version 2.0](LICENSE).

Copyright 2026 Anthropic PBC.
