# Security Policy

## Reporting a vulnerability

This repository is maintained by [Anthropic](https://www.anthropic.com/). If you find a security issue in this plugin, please report it privately through HackerOne and do not open a public GitHub issue.

Anthropic's security program is managed on HackerOne. Report validated vulnerabilities through the [HackerOne submission form](https://hackerone.com/4f1f16ba-10d3-4d09-9ecc-c721aad90f24/embedded_submissions/new). Program guidelines are on the [Anthropic HackerOne page](https://hackerone.com/anthropic).

In your report, include a description of the issue, steps to reproduce it, its potential impact, and a suggested fix if you have one.

## Scope

This policy covers the contents of this repository: the skill, agent, and connector definitions. The plugin holds no client data and runs no server; data flows through the third-party connectors listed in [README.md](README.md). Report vulnerabilities in those third-party services, or in Claude itself, to their respective maintainers.

## Response

This repository is a reference implementation and is not actively monitored. Reports through HackerOne reach Anthropic's security team, but fixes to this repository are best effort and not guaranteed.

## Disclosure

We follow coordinated disclosure. After a fix is available, we will publish a security advisory on GitHub. We ask that reporters refrain from public disclosure until a fix has been released or 90 days have passed since the initial report, whichever comes first.
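
As a minimal sketch of the "whichever comes first" rule, the snippet below computes the earliest date for public disclosure. It assumes the 90 days are calendar days counted from the date of the initial report and ignores time zones. The function name, its parameters, and the example dates are hypothetical and are not part of this repository.

```python
from datetime import date, timedelta
from typing import Optional

# Assumption: the 90-day window is counted in calendar days.
DISCLOSURE_WINDOW = timedelta(days=90)


def earliest_disclosure_date(
    reported_on: date, fix_released_on: Optional[date] = None
) -> date:
    """Hypothetical helper: the earlier of the fix release and the 90-day mark."""
    deadline = reported_on + DISCLOSURE_WINDOW
    if fix_released_on is None:
        # No fix has been released, so only the 90-day mark applies.
        return deadline
    return min(fix_released_on, deadline)


# Hypothetical dates, for illustration only.
reported = date(2025, 1, 1)
print(earliest_disclosure_date(reported))                     # 2025-04-01
print(earliest_disclosure_date(reported, date(2025, 2, 10)))  # 2025-02-10
```

Because fixes are best effort, the case with no fix date matters: the 90-day mark still applies even if no fix is released.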
